# Explanatory Output Style Plugin

This plugin recreates the deprecated Explanatory output style as a SessionStart
hook.

WARNING: Install this plugin only if you accept the token cost of its additional
instructions and output.

## What it does

When enabled, this plugin automatically adds instructions at the start of each
session that encourage Claude to:

1. Provide educational insights about implementation choices
2. Explain codebase patterns and decisions
3. Balance task completion with learning opportunities

## How it works

The plugin uses a SessionStart hook to inject additional context into every
session. This context instructs Claude to provide brief educational explanations
before and after writing code, formatted as:

```
`★ Insight ─────────────────────────────────────`
[2-3 key educational points]
`─────────────────────────────────────────────────`
```
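
As a minimal sketch of the mechanism (not this plugin's actual source), a hook
command could print a JSON payload that carries the extra context. The payload
fields (`hookSpecificOutput`, `hookEventName`, `additionalContext`) are assumed
here and should be checked against the Claude Code hooks reference. The
`build_hook_output` helper and the instruction wording are hypothetical.

```python
import json

# The insight template from this README.
INSIGHT_FORMAT = (
    "`★ Insight ─────────────────────────────────────`\n"
    "[2-3 key educational points]\n"
    "`─────────────────────────────────────────────────`"
)


def build_hook_output() -> str:
    """Hypothetical helper: return the JSON text the hook prints to stdout."""
    # Illustrative wording, not the plugin's real instructions.
    context = (
        "Before and after writing code, give brief educational explanations "
        "formatted as:\n" + INSIGHT_FORMAT
    )
    # Assumed payload shape; verify against the hooks reference.
    payload = {
        "hookSpecificOutput": {
            "hookEventName": "SessionStart",
            "additionalContext": context,
        }
    }
    return json.dumps(payload)


if __name__ == "__main__":
    print(build_hook_output())
```

Building the payload with `json.dumps` takes care of escaping the newlines and
non-ASCII characters in the template.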

## Usage

Once installed, the plugin activates automatically at the start of every
session. No additional configuration is needed.

The insights focus on:

- Specific implementation choices for your codebase
- Patterns and conventions in your code
- Trade-offs and design decisions
- Codebase-specific details rather than general programming concepts

## Migration from Output Styles

This plugin replaces the deprecated "Explanatory" output style setting. If you
previously used:

```json
{
  "outputStyle": "Explanatory"
}
```

you can now get the same behavior by installing this plugin instead.
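
Once the plugin is installed, the old setting can probably be removed. This is a
small sketch of that cleanup, assuming the settings are plain JSON with
`outputStyle` as a top-level key. The `drop_explanatory_style` helper and the
`someOtherSetting` key are hypothetical.

```python
import json


def drop_explanatory_style(settings_text: str) -> str:
    """Hypothetical helper: remove the deprecated setting, keep all others."""
    # Assumes a JSON object with "outputStyle" at the top level.
    settings = json.loads(settings_text)
    # Leave any other output style value in place.
    if settings.get("outputStyle") == "Explanatory":
        del settings["outputStyle"]
    return json.dumps(settings, indent=2)


if __name__ == "__main__":
    # "someOtherSetting" is a made-up key standing in for unrelated settings.
    before = '{"outputStyle": "Explanatory", "someOtherSetting": true}'
    print(drop_explanatory_style(before))
```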

More generally, this SessionStart hook pattern is roughly equivalent to
CLAUDE.md in that both add context to a session, but the hook is more flexible
and can be distributed through plugins.
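
One way to picture that flexibility: CLAUDE.md is static text, while a hook can
compute its context when the session starts. The sketch below assumes the hook
runs from the project directory and that plain text printed to stdout is added
as context. The `build_context` helper, the marker files, and the wording are
hypothetical.

```python
from pathlib import Path

# Hypothetical mapping from marker files to extra instructions.
HINTS = {
    "pyproject.toml": "Point out Python packaging conventions.",
    "package.json": "Point out JavaScript tooling conventions.",
}


def build_context(project_dir: Path) -> str:
    """Hypothetical helper: tailor the context to the files that exist."""
    lines = ["Explain implementation choices specific to this codebase."]
    for marker, hint in HINTS.items():
        if (project_dir / marker).exists():
            lines.append(hint)
    return "\n".join(lines)


if __name__ == "__main__":
    # Assumes the working directory is the project root and that stdout
    # is used as additional context.
    print(build_context(Path.cwd()))
```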

Note: Output styles for tasks other than software development are better
expressed as
[subagents](https://docs.claude.com/en/docs/claude-code/sub-agents), not as
SessionStart hooks. Subagents change the system prompt, while SessionStart hooks
add to the default system prompt.
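
A toy model of the difference, assuming that changing the system prompt can be
treated as swapping it out entirely. This is not how Claude Code assembles
prompts internally, and every name and string here is hypothetical.

```python
# Hypothetical stand-in for the default software development prompt.
DEFAULT_PROMPT = "You help with software development."


def with_session_start_hook(extra_context: str) -> str:
    # The default prompt stays and the hook's context is appended to it.
    return DEFAULT_PROMPT + "\n\n" + extra_context


def with_subagent(subagent_prompt: str) -> str:
    # Simplifying assumption: the subagent's prompt replaces the default.
    return subagent_prompt


if __name__ == "__main__":
    print(with_session_start_hook("Add educational insights."))
    print(with_subagent("You help with editing prose."))
```

In this model, a hook cannot remove the software development framing, which is
why unrelated tasks fit subagents better.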

## Managing changes

- Disable the plugin - turn it off but keep the code installed on your device
- Uninstall the plugin - remove the code from your device
- Update the plugin - create a local copy that you can personalize
  - Hint: Ask Claude to read
    https://docs.claude.com/en/docs/claude-code/plugins.md and set it up for
    you!
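
To make the local copy yourself, a minimal sketch is to duplicate the plugin
directory before editing it. The `make_local_copy` helper and its command-line
arguments are hypothetical, and registering the copy with Claude Code is a
separate step covered in the plugins documentation.

```python
import shutil
import sys
from pathlib import Path


def make_local_copy(source: Path, destination: Path) -> Path:
    """Hypothetical helper: copy the plugin directory so it can be edited."""
    # copytree raises FileExistsError if destination already exists,
    # so an earlier personalized copy is not overwritten.
    shutil.copytree(source, destination)
    return destination


if __name__ == "__main__" and len(sys.argv) == 3:
    # Hypothetical arguments: <plugin directory> <destination directory>
    print(make_local_copy(Path(sys.argv[1]), Path(sys.argv[2])))
```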
